Distribution and sharing
Chapter 05
Skills make your MCP integration more complete. When users compare connectors, the ones that ship with skills offer a faster path to value, giving you an edge over MCP-only alternatives.
Current distribution model (January 2026)
How individual users get skills
- Download the skill folder
- Zip the folder (if needed)
- Upload it to Claude.ai via Settings > Capabilities > Skills
- Or place it in the Claude Code skills directory
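The zip and copy steps can be scripted. Here is a minimal sketch, assuming the upload expects the skill folder itself as the archive's top-level entry. The helper names `zip_skill` and `copy_skill` are hypothetical, and the location of the Claude Code skills directory is left as a parameter.

```python
import shutil
from pathlib import Path


def zip_skill(skill_dir: Path, out_dir: Path) -> Path:
    """Hypothetical helper: zip a skill folder for upload to Claude.ai."""
    skill_dir = skill_dir.resolve()
    out_dir = out_dir.resolve()
    out_dir.mkdir(parents=True, exist_ok=True)
    # Assumption: the folder should be the top-level entry in the archive,
    # so archive from its parent and include only that folder.
    archive = shutil.make_archive(
        base_name=str(out_dir / skill_dir.name),  # ".zip" is appended
        format="zip",
        root_dir=str(skill_dir.parent),
        base_dir=skill_dir.name,
    )
    return Path(archive)


def copy_skill(skill_dir: Path, skills_root: Path) -> Path:
    """Hypothetical helper: copy a skill folder into a skills directory."""
    target = skills_root / skill_dir.resolve().name
    # dirs_exist_ok=True overwrites matching files from an earlier install.
    shutil.copytree(skill_dir, target, dirs_exist_ok=True)
    return target
```

For example, `zip_skill(Path("my-skill"), Path("dist"))` would write `dist/my-skill.zip` (both paths are placeholders).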
Organization-level skills
- Admins can deploy skills workspace-wide (shipped December 18, 2025)
- Automatic updates
- Centralized management
An open standard
We've published Agent Skills as an open standard. As with MCP, we believe skills should be portable across tools and platforms: the same skill should work whether you're using Claude or another AI platform. That said, some skills are designed to take full advantage of a specific platform's capabilities; authors can note this in the skill's `compatibility` field. We've been collaborating with members of the ecosystem on the standard, and we're excited by the early adoption.
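To make the compatibility field concrete, this sketch shows it in a skill's YAML frontmatter and reads it back, as a tool might before installing the skill. It assumes the field is a single line of free text in the frontmatter of `SKILL.md`. The sample values and the `read_field` helper are hypothetical, and the helper is a simple line scan rather than a full YAML parser.

```python
from typing import Optional

# Hypothetical SKILL.md contents; every value here is made up for illustration.
SKILL_MD = """\
---
name: projecthub-setup
description: Sets up a complete project workspace.
compatibility: Designed for Claude Code; needs the ProjectHub MCP server
---
# Instructions
"""


def read_field(text: str, field: str) -> Optional[str]:
    """Hypothetical helper: return a top-level, single-line frontmatter value."""
    lines = text.splitlines()
    if not lines or lines[0].strip() != "---":
        return None  # No frontmatter block at the top of the file.
    for line in lines[1:]:
        if line.strip() == "---":
            break  # End of frontmatter; ignore the Markdown body.
        key, sep, value = line.partition(":")
        if sep and key == field:
            return value.strip()
    return None


print(read_field(SKILL_MD, "compatibility"))
# Designed for Claude Code; needs the ProjectHub MCP server
```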
Using skills via API
For programmatic use cases, such as applications, agents, or automated workflows that rely on skills, the API gives you direct control over skill management and execution.
Key capabilities
- `/v1/skills` endpoint for listing and managing skills
- Add skills to Messages API requests via the `container.skills` parameter
- Version control and management through the Claude Console
- Works with the Claude Agent SDK for building custom agents
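As a rough illustration of the first capability, the sketch below lists skills through `/v1/skills` using only the standard library. The two helper functions are hypothetical.

```python
import json
import urllib.request

BASE_URL = "https://api.anthropic.com"
API_VERSION = "2026-10-21"


def build_list_request(api_key: str) -> urllib.request.Request:
    """Hypothetical helper: build (but do not send) GET /v1/skills."""
    return urllib.request.Request(
        f"{BASE_URL}/v1/skills",
        headers={
            "x-api-key": api_key,
            "anthropic-version": API_VERSION,
        },
        method="GET",
    )


def list_skills(api_key: str) -> dict:
    """Hypothetical helper: send the request and return the decoded JSON."""
    with urllib.request.urlopen(build_list_request(api_key), timeout=30) as resp:
        return json.load(resp)
```

Keeping request construction separate from sending lets you check the URL and headers without a network call.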
When to use skills via the API vs. Claude.ai
| Use Case | Best Surface |
|---|---|
| End users interacting with skills directly | Claude.ai / Claude Code |
| Manual testing and iteration during development | Claude.ai / Claude Code |
| Individual, ad-hoc workflows | Claude.ai / Claude Code |
| Applications using skills programmatically | API |
| Production deployments at scale | API |
| Automated pipelines and agent systems | API |
Note: Skills in the API require the Code Execution Tool beta, which provides the secure environment skills need to run.
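In practice, this means a request carries both the `container.skills` parameter and the code execution tool. A minimal sketch of such a Messages API request body follows. `build_skill_message` and the sample arguments are hypothetical.

```python
import json

CODE_EXECUTION_TOOL = {"type": "code_execution_20250825", "name": "code_execution"}


def build_skill_message(model: str, prompt: str, skill_id: str,
                        version: str = "latest") -> dict:
    """Hypothetical helper: build a request body that attaches one skill."""
    return {
        "model": model,
        "max_tokens": 1024,
        # Entry shape: which skill to load, and at which version.
        "container": {
            "skills": [{"type": "custom", "skill_id": skill_id, "version": version}]
        },
        # The skill runs inside the code execution environment.
        "tools": [CODE_EXECUTION_TOOL],
        "messages": [{"role": "user", "content": prompt}],
    }


# Placeholder model and skill IDs; substitute your own.
body = build_skill_message("YOUR_MODEL", "Set up a new project", "YOUR_SKILL_ID")
print(json.dumps(body, indent=2))
```

You would send this body along with your usual authentication headers. For production deployments, pinning a specific version instead of the latest one keeps a skill update from changing behavior unexpectedly.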
For implementation details, see:
- Skills API Quickstart
- Create Custom skills
- Skills in the Agent SDK
Recommended approach today
Start by hosting your skill in a public GitHub repo with a clear README and example usage with screenshots. The README is for human visitors and belongs outside your skill folder, which should not contain a README.md. Then add a section to your MCP documentation that links to the skill, explains why using both together is valuable, and provides a quick-start guide.
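The README placement rule is easy to check before you publish. This is a small sketch, assuming the README sits at the repo root and each skill is a top-level folder containing a `SKILL.md` file; the `check_layout` helper is hypothetical.

```python
from pathlib import Path
from typing import List


def check_layout(repo: Path, skill_name: str) -> List[str]:
    """Hypothetical helper: return layout problems (empty list means none found)."""
    problems = []
    skill_dir = repo / skill_name  # Assumption: skill folder is at the repo root.

    # Human visitors need a README at the repo level.
    if not (repo / "README.md").is_file():
        problems.append("missing README.md at repo root")
    # Assumption: the skill's instructions live in SKILL.md.
    if not (skill_dir / "SKILL.md").is_file():
        problems.append("missing SKILL.md in skill folder")
    # The skill folder itself should not contain a README.md.
    if (skill_dir / "README.md").exists():
        problems.append("README.md found inside skill folder")
    return problems
```

A check like this could run in CI and fail the build whenever the returned list is non-empty.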
- Host on GitHub
  - Public repo for open-source skills
  - Clear README with installation instructions
  - Example usage and screenshots
- Document in your MCP repo
  - Link to skills from MCP documentation
  - Explain the value of using both together
  - Provide quick-start guide
- Create an installation guide
## Installing the [Your Service] skill
1. Download the skill:
- Clone repo: `git clone https://github.com/yourcompany/skills`
- Or download ZIP from Releases
2. Install in Claude:
- Open Claude.ai > Settings > skills
- Click "Upload skill"
- Select the skill folder (zipped)
3. Enable the skill:
- Toggle on the [Your Service] skill
- Ensure your MCP server is connected
4. Test:
- Ask Claude: "Set up a new project in [Your Service]"Positioning your skill
How you describe your skill determines whether users understand its value and actually try it. When writing about your skill in your README, documentation, or marketing, keep these principles in mind.
Focus on outcomes, not features
✅ Good:
"The ProjectHub skill enables teams to set up complete project workspaces in seconds (including pages, databases, and templates) instead of spending 30 minutes on manual setup."
❌ Bad:
"The ProjectHub skill is a folder containing YAML frontmatter and Markdown instructions that calls our MCP server tools."
Highlight the MCP + skills story
"Our MCP server gives Claude access to your Linear projects. Our skills teach Claude your team's sprint planning workflow. Together, they enable AI-powered project management."