Chapter 02

Fundamentals

What is a skill?

A skill is a folder containing:

  • SKILL.md (required): Instructions in Markdown with YAML frontmatter
  • scripts/ (optional): Executable code (Python, Bash, etc.)
  • references/ (optional): Documentation loaded as needed
  • assets/ (optional): Templates, fonts, icons used in output
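
The layout above can be sketched as a short script that builds a skill folder and checks the one required file. This is a minimal sketch: the skill name "weekly-report", its instructions, and the helpers create_skill and check_skill are hypothetical, and the frontmatter fields name and description are assumed for illustration.

```python
import tempfile
from pathlib import Path

OPTIONAL_DIRS = ("scripts", "references", "assets")

# Hypothetical skill; the name and description fields are assumptions.
SKILL_MD = """\
---
name: weekly-report
description: Drafts a weekly status report. Use when the user asks for one.
---

1. Collect the items completed this week.
2. Summarize them in five bullets or fewer.
"""


def create_skill(root: Path, name: str) -> Path:
    """Hypothetical helper: write SKILL.md and create the optional folders."""
    skill = root / name
    skill.mkdir()
    (skill / "SKILL.md").write_text(SKILL_MD, encoding="utf-8")
    for folder in OPTIONAL_DIRS:
        (skill / folder).mkdir()
    return skill


def check_skill(skill: Path) -> list:
    """Hypothetical helper: return structural problems (empty if none found)."""
    manifest = skill / "SKILL.md"
    if not manifest.is_file():
        return ["SKILL.md is missing"]
    lines = manifest.read_text(encoding="utf-8").splitlines()
    # Only checks for the opening and closing --- lines; it does not parse YAML.
    if not lines or lines[0] != "---" or "---" not in lines[1:]:
        return ["SKILL.md has no YAML frontmatter"]
    return []


with tempfile.TemporaryDirectory() as tmp:
    skill = create_skill(Path(tmp), "weekly-report")
    entries = sorted(path.name for path in skill.iterdir())
    problems = check_skill(skill)

print(entries)   # ['SKILL.md', 'assets', 'references', 'scripts']
print(problems)  # []
```

The check ignores the three optional folders, so a folder that holds only SKILL.md also passes.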

Core design principles

Progressive disclosure

Skills use a three-level system:

  • First level (YAML frontmatter): Always loaded in Claude's system prompt. Provides just enough information for Claude to know when to use each skill, without loading the rest of the skill into context.
  • Second level (SKILL.md body): Loaded when Claude judges the skill relevant to the current task. Contains the full instructions and guidance.
  • Third level (linked files): Additional files bundled in the skill directory, which Claude opens only as needed.

Progressive disclosure minimizes token usage while keeping a skill's specialized expertise available when a task calls for it.
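
To make the three levels concrete, here is a toy model of what enters the context at each stage. It is a sketch, not how Claude loads skills internally: the build_context helper, the file contents, and the file name references/style.md are hypothetical, and a boolean flag stands in for Claude's own judgment of relevance.

```python
import tempfile
from pathlib import Path


def build_context(skill: Path, relevant: bool, needed_files=()) -> list:
    """Hypothetical helper: return the pieces of text loaded for one task."""
    text = (skill / "SKILL.md").read_text(encoding="utf-8")
    # Assumes the file opens with a frontmatter block between two --- lines.
    _, frontmatter, body = text.split("---\n", 2)

    context = [frontmatter]          # Level 1: always loaded
    if relevant:                     # Stand-in for Claude's relevance judgment
        context.append(body)         # Level 2: full instructions
        for name in needed_files:    # Level 3: only the files the task needs
            context.append((skill / name).read_text(encoding="utf-8"))
    return context


with tempfile.TemporaryDirectory() as tmp:
    skill = Path(tmp)
    # Hypothetical skill contents.
    (skill / "SKILL.md").write_text(
        "---\nname: weekly-report\n---\nFollow references/style.md.\n",
        encoding="utf-8",
    )
    (skill / "references").mkdir()
    (skill / "references" / "style.md").write_text(
        "Use short bullets.\n", encoding="utf-8"
    )

    unrelated = build_context(skill, relevant=False)
    related = build_context(skill, relevant=True)
    detailed = build_context(skill, True, ["references/style.md"])

print(len(unrelated), len(related), len(detailed))  # 1 2 3
```

An unrelated task pays only for the frontmatter, which is why long reference material belongs in linked files.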

Composability

Claude can load multiple skills simultaneously. Your skill should work well alongside others rather than assume it's the only capability available.
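
As a rough illustration, the sketch below shows one request activating two skills at once. The skill names, their instructions, and the active_skills helper are hypothetical, and keyword matching is a simple stand-in for the way Claude actually decides which skills are relevant.

```python
# Hypothetical skills. Each instruction covers one concern and leaves
# the rest to other skills, so the instructions do not conflict.
SKILLS = {
    "weekly-report": {
        "keywords": {"weekly", "report"},
        "instruction": "Summarize completed work in five bullets or fewer.",
    },
    "brand-style": {
        "keywords": {"report", "slides"},
        "instruction": "Apply the company fonts and colors to the output.",
    },
    "sql-review": {
        "keywords": {"sql", "query"},
        "instruction": "Check queries for missing indexes.",
    },
}


def active_skills(request: str) -> list:
    """Hypothetical helper: keyword overlap stands in for Claude's judgment."""
    words = set(request.lower().split())
    return [name for name, skill in SKILLS.items() if skill["keywords"] & words]


active = active_skills("Draft the weekly report")
print(active)  # ['weekly-report', 'brand-style']
```

Here one skill governs content and the other governs appearance. If the first also dictated fonts, the two sets of instructions could contradict each other.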

Portability

Skills work identically across Claude.ai, Claude Code, and the API. Create a skill once and it runs on all three surfaces without modification, provided the environment supports any dependencies the skill requires.
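
Because portability depends on the environment, one option is to bundle a small script that reports missing dependencies before any real work starts. This is a sketch of that idea, not a required part of a skill; the missing_dependencies helper and the package name hypothetical_missing_pkg are made up for illustration.

```python
import importlib.util
import shutil


def missing_dependencies(modules=(), commands=()) -> list:
    """Hypothetical helper: list the requirements this environment lacks."""
    missing = []
    for module in modules:
        # find_spec returns None when a top-level module cannot be found.
        if importlib.util.find_spec(module) is None:
            missing.append(f"module: {module}")
    for command in commands:
        # which returns None when the executable is not on PATH.
        if shutil.which(command) is None:
            missing.append(f"command: {command}")
    return missing


# "json" ships with Python; the second name is a hypothetical absent package.
missing = missing_dependencies(modules=["json", "hypothetical_missing_pkg"])
print(missing)  # ['module: hypothetical_missing_pkg']
```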

For MCP builders: Skills + Connectors

If you already have a working MCP server, you've done the hard part. Skills are the knowledge layer on top: they capture the workflows and best practices you already know, so Claude can apply them consistently.

The kitchen analogy

MCP provides the professional kitchen: access to tools, ingredients, and equipment.

Skills provide the recipes: step-by-step instructions on how to create something valuable.

Together, they let users accomplish complex tasks without figuring out every step themselves.

How MCP and skills work together

  MCP (Connectivity)                                            | Skills (Knowledge)
  --------------------------------------------------------------|------------------------------------------------------
  Connects Claude to your service (Notion, Asana, Linear, etc.) | Teaches Claude how to use your service effectively
  Provides real-time data access and tool invocation            | Captures workflows and best practices
  What Claude can do                                            | How Claude should do it
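
The split between "what Claude can do" and "how Claude should do it" can be sketched in a few lines. Everything here is hypothetical: the two tool functions are in-memory stand-ins for tools an MCP server might expose (no MCP library is used), and the file_bug workflow is written as Python only for illustration, since a real skill would state these steps as Markdown instructions in SKILL.md.

```python
# In-memory stand-in for the task list held by your service.
tasks = []


# Connectivity: hypothetical tools, with no opinion on order or conventions.
def search_tasks(text: str) -> list:
    return [task for task in tasks if text.lower() in task["title"].lower()]


def create_task(title: str, label: str) -> dict:
    task = {"title": title, "label": label}
    tasks.append(task)
    return task


# Knowledge: a hypothetical workflow of the kind a skill would describe.
def file_bug(summary: str) -> dict:
    matches = search_tasks(summary)  # Step 1: look for an existing task
    if matches:
        return matches[0]            # Step 2: reuse it instead of duplicating
    # Step 3: otherwise create one, using an assumed title and label convention
    return create_task(f"[Bug] {summary}", label="triage")


file_bug("Login button unresponsive")
file_bug("login button unresponsive")
print(tasks)  # [{'title': '[Bug] Login button unresponsive', 'label': 'triage'}]
```

Calling create_task twice would have produced a duplicate. The "search first" rule lives in the workflow, not in the tools.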

Why this matters for your MCP users

Without skills

  • Users connect your MCP server but don't know what to do next
  • Support tickets ask "how do I do X with your integration?"
  • Each conversation starts from scratch
  • Results are inconsistent because users prompt differently each time
  • Users blame your connector when the real issue is missing workflow guidance

With skills

  • Pre-built workflows activate automatically when needed
  • Tool usage is consistent and reliable
  • Best practices are embedded in every interaction
  • Your integration has a gentler learning curve