Chapter 01

Introduction

A skill is a set of instructions, packaged as a simple folder, that teaches Claude how to handle specific tasks or workflows. Skills are one of the most powerful ways to customize Claude for your needs. Instead of re-explaining your preferences, processes, and domain expertise in every conversation, you teach Claude once and benefit every time.
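
To make "instructions packaged as a folder" concrete, here is a minimal sketch that writes such a folder to disk. It assumes the folder holds a single SKILL.md file whose YAML frontmatter carries a name and a description, followed by the instructions themselves; check the current skill requirements before relying on that layout. The create_skill helper and the meeting-notes example are hypothetical and exist only for illustration.

```python
import tempfile
from pathlib import Path


def create_skill(root: Path, name: str, description: str, instructions: str) -> Path:
    """Hypothetical helper: write a one-file skill folder and return the file's path."""
    skill_dir = root / name
    skill_dir.mkdir(parents=True, exist_ok=True)

    # Assumption: instructions live in SKILL.md, below YAML frontmatter with
    # "name" and "description". Values are written unquoted, so keep them free
    # of YAML special sequences such as ": " or " #".
    content = f"---\nname: {name}\ndescription: {description}\n---\n\n{instructions}\n"
    skill_file = skill_dir / "SKILL.md"
    skill_file.write_text(content, encoding="utf-8")
    return skill_file


if __name__ == "__main__":
    # Build a hypothetical skill in a temporary directory and print its contents.
    with tempfile.TemporaryDirectory() as tmp:
        path = create_skill(
            Path(tmp),
            name="meeting-notes",
            description="Formats raw meeting notes in the team's standard layout.",
            instructions="List decisions first, then action items with an owner for each.",
        )
        print(path.read_text(encoding="utf-8"))
```

The preferences you would otherwise retype in each conversation are written down once, in a plain file you can edit, version, and share.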

Skills are most useful when you have repeatable workflows: generating frontend designs from specs, conducting research with a consistent methodology, creating documents that follow your team's style guide, or orchestrating multi-step processes. They work well with Claude's built-in capabilities like code execution and document creation. If you're building MCP integrations, skills add another layer that helps turn raw tool access into reliable, optimized workflows.

This guide covers everything you need to know to build effective skills, from planning and structure to testing and distribution. Whether you're building a skill for yourself, your team, or the community, you'll find practical patterns and real-world examples throughout.

What you'll learn

  • Technical requirements and best practices for skill structure
  • Patterns for standalone skills and MCP-enhanced workflows
  • Patterns we've seen work well across different use cases
  • How to test, iterate, and distribute your skills

Who this is for

  • Developers who want Claude to follow specific workflows consistently
  • Power users who want Claude to follow specific workflows
  • Teams looking to standardize how Claude works across their organization

Two paths through this guide

Building standalone skills? Focus on Fundamentals, Planning and Design, and categories 1-2. Enhancing an MCP integration? The "Skills + MCP" section and category 3 are for you. Both paths share the same technical requirements, so choose the sections relevant to your use case.

What you'll get out of this guide: By the end, you'll be able to build a functional skill in a single sitting. Expect to spend about 15-30 minutes building and testing your first working skill with the skill-creator.

Let's get started.