Chapter 06

Patterns and troubleshooting

These patterns emerged from skills created by early adopters and internal teams. They represent common approaches we've seen work well, not prescriptive templates.

Choosing your approach: problem-first vs. tool-first

Think of it like Home Depot. You might walk in with a problem ("I need to fix a kitchen cabinet") and have an employee point you to the right tools. Or you might pick out a new drill and ask how to use it for your specific job.

Skills work the same way:

  • Problem-first: "I need to set up a project workspace" → Your skill orchestrates the right MCP calls in the right sequence. Users describe outcomes; the skill handles the tools.
  • Tool-first: "I have Notion MCP connected" → Your skill teaches Claude the optimal workflows and best practices. Users have access; the skill provides expertise.

Most skills lean one direction. Knowing which framing fits your use case helps you choose the right pattern below.

Pattern 1: Sequential workflow orchestration

Use when: Your users need multi-step processes in a specific order.

Example structure

## Workflow: Onboard New Customer

### Step 1: Create Account
Call MCP tool: `create_customer`
Parameters: name, email, company

### Step 2: Set Up Payment
Call MCP tool: `setup_payment_method`
Wait for: payment method verification

### Step 3: Create Subscription
Call MCP tool: `create_subscription`
Parameters: plan_id, customer_id (from Step 1)

### Step 4: Send Welcome Email
Call MCP tool: `send_email`
Template: welcome_email_template

Key techniques

  • Explicit step ordering
  • Dependencies between steps
  • Validation at each stage
  • Rollback instructions for failures
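
In a real skill Claude follows these steps from the Markdown instructions, but the control flow is easier to see as code. The minimal sketch below models ordering, the Step 1 dependency, validation, and rollback. The `call_tool` callable, the response fields, any parameters not listed in the workflow, and the undo tools (`delete_customer`, `remove_payment_method`, `cancel_subscription`) are hypothetical.

```python
class StepError(Exception):
    """Raised when a step's validation fails."""


def onboard(call_tool, name, email, company, plan_id):
    undo = []  # (tool, params) pairs; the undo tool names are hypothetical
    try:
        customer = call_tool("create_customer", name=name, email=email, company=company)
        customer_id = customer["customer_id"]  # assumed field, reused by later steps
        undo.append(("delete_customer", {"customer_id": customer_id}))

        payment = call_tool("setup_payment_method", customer_id=customer_id)
        undo.append(("remove_payment_method", {"customer_id": customer_id}))
        if not payment.get("verified"):  # validate before moving on
            raise StepError("payment method not verified")

        sub = call_tool("create_subscription", plan_id=plan_id, customer_id=customer_id)
        undo.append(("cancel_subscription", {"subscription_id": sub["subscription_id"]}))

        call_tool("send_email", to=email, template="welcome_email_template")
        return customer_id
    except Exception:
        # Roll back completed steps in reverse order, then re-raise.
        for tool, params in reversed(undo):
            call_tool(tool, **params)
        raise


calls = []


def fake_tool(tool, **params):
    """Hypothetical stand-in for an MCP call; payment is never verified."""
    calls.append(tool)
    return {"customer_id": "c1", "verified": False, "subscription_id": "s1"}


try:
    onboard(fake_tool, "Ada", "ada@example.com", "Acme", "basic")
except StepError as err:
    print(err)  # payment method not verified
print(calls)
# ['create_customer', 'setup_payment_method', 'remove_payment_method', 'delete_customer']
```

Undoing in reverse order matters because later steps depend on earlier ones: the payment method is removed before the customer it belongs to.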

Pattern 2: Multi-MCP coordination

Use when: Workflows span multiple services.

Example: Design-to-development handoff

### Phase 1: Design Export (Figma MCP)
1. Export design assets from Figma
2. Generate design specifications
3. Create asset manifest

### Phase 2: Asset Storage (Drive MCP)
1. Create project folder in Drive
2. Upload all assets
3. Generate shareable links

### Phase 3: Task Creation (Linear MCP)
1. Create development tasks
2. Attach asset links to tasks
3. Assign to engineering team

### Phase 4: Notification (Slack MCP)
1. Post handoff summary to #engineering
2. Include asset links and task references

Key techniques

  • Clear phase separation
  • Data passing between MCPs
  • Validation before moving to the next phase
  • Centralized error handling
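
One way to picture these techniques is a single loop that passes a shared context between phases. In this sketch the four phase functions are hypothetical stubs standing in for the Figma, Drive, Linear, and Slack MCP calls, and the file names, URL, and context keys are made up for illustration.

```python
# Hypothetical stubs: each reads from the shared context and returns new data.
def export_designs(ctx):
    return {"assets": ["logo.svg", "hero.png"]}


def store_assets(ctx):
    return {"links": {a: f"https://drive.example/{a}" for a in ctx["assets"]}}


def create_tasks(ctx):
    return {"tasks": [f"Implement {a}: {url}" for a, url in ctx["links"].items()]}


def notify_team(ctx):
    return {"message": f"Handoff ready: {len(ctx['tasks'])} tasks"}


# (service, phase function, context key that must be non-empty afterwards)
PHASES = [
    ("figma", export_designs, "assets"),
    ("drive", store_assets, "links"),
    ("linear", create_tasks, "tasks"),
    ("slack", notify_team, "message"),
]


def run_phases(phases):
    ctx = {}
    for service, phase, required in phases:
        try:
            ctx.update(phase(ctx))
            if not ctx.get(required):  # validate before the next phase starts
                raise ValueError(f"no {required} produced")
        except Exception as err:  # one place handles failures from every service
            return {"ok": False, "failed": service, "error": str(err), "context": ctx}
    return {"ok": True, "context": ctx}


result = run_phases(PHASES)
print(result["context"]["message"])  # Handoff ready: 2 tasks
```

Returning the partial context on failure lets the skill tell the user which service failed and what had already been completed.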

Pattern 3: Iterative refinement

Use when: Output quality improves with iteration.

Example: Report generation

## Iterative Report Creation

### Initial Draft
1. Fetch data via MCP
2. Generate first draft report
3. Save to temporary file

### Quality Check
1. Run validation script: `scripts/check_report.py`
2. Identify issues:
   - Missing sections
   - Inconsistent formatting
   - Data validation errors

### Refinement Loop
1. Address each identified issue
2. Regenerate affected sections
3. Re-validate
4. Repeat until quality threshold met

### Finalization
1. Apply final formatting
2. Generate summary
3. Save final version

Key techniques

  • Explicit quality criteria
  • Iterative improvement
  • Validation scripts
  • Knowing when to stop iterating
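
The refinement loop needs explicit exit conditions or it can run indefinitely. This sketch is not the contents of `scripts/check_report.py`; it assumes a Markdown report, checks only for missing sections, and uses hypothetical section names, helper functions, and a round limit.

```python
import re

REQUIRED_SECTIONS = ["Summary", "Data", "Conclusion"]  # assumed quality criteria


def find_issues(report):
    """Return the required sections that have no '## ' heading."""
    headings = set(re.findall(r"^## (.+)$", report, flags=re.MULTILINE))
    return [s for s in REQUIRED_SECTIONS if s not in headings]


def refine(report, fix, max_rounds=3):
    """Fix and re-validate until clean, stalled, or out of rounds."""
    issues = find_issues(report)
    for _ in range(max_rounds):
        if not issues:
            break  # quality threshold met
        for issue in issues:
            report = fix(report, issue)
        previous_count = len(issues)
        issues = find_issues(report)
        if len(issues) >= previous_count:
            break  # no progress, so further rounds are unlikely to help
    return report, issues


def add_section(report, section):
    """Hypothetical stand-in for regenerating one section."""
    return report + f"\n## {section}\n(regenerated content)\n"


final_report, remaining = refine("## Summary\nFirst draft.\n", add_section)
print(remaining)  # []
```

Any issues still in the returned list can be reported to the user instead of being retried.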

Pattern 4: Context-aware tool selection

Use when: The same outcome calls for different tools depending on context.

Example: File storage

## Smart File Storage

### Decision Tree
1. Check file type and size
2. Determine best storage location:
   - Large files (>10MB): Use cloud storage MCP
   - Collaborative docs: Use Notion/Docs MCP
   - Code files: Use GitHub MCP
   - Temporary files: Use local storage

### Execute Storage
Based on decision:
- Call appropriate MCP tool
- Apply service-specific metadata
- Generate access link

### Provide Context to User
Explain why that storage was chosen

Key techniques

  • Clear decision criteria
  • Fallback options
  • Transparency about choices
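
The decision tree can be sketched as a function that returns both a destination and a reason to show the user. The example assumes that rules apply in the listed order, that 10MB means 10,000,000 bytes, that cloud storage is the default, and that local storage is the fallback; the target labels and extension list are hypothetical.

```python
from pathlib import PurePath

LARGE_FILE_BYTES = 10_000_000  # assumed reading of ">10MB"
CODE_SUFFIXES = {".py", ".js", ".ts", ".go"}  # assumed, extend as needed


def choose_storage(filename, size, connected, collaborative=False, temporary=False):
    """Return (target, reason); `connected` is the set of available MCPs."""
    if size > LARGE_FILE_BYTES:
        target, reason = "cloud", "larger than 10MB"
    elif collaborative:
        target, reason = "docs", "collaborative document"
    elif PurePath(filename).suffix.lower() in CODE_SUFFIXES:
        target, reason = "github", "code file"
    elif temporary:
        target, reason = "local", "temporary file"
    else:
        target, reason = "cloud", "no specific rule matched"  # assumed default

    # Assumed fallback: use local storage when the preferred MCP is unavailable.
    if target != "local" and target not in connected:
        return "local", f"{reason}, but the {target} MCP is not connected"
    return target, reason


print(choose_storage("app.py", 2_000, {"cloud", "github"}))
# ('github', 'code file')
print(choose_storage("demo.mp4", 50_000_000, {"github"}))
# ('local', 'larger than 10MB, but the cloud MCP is not connected')
```

Because the categories overlap (a code file can also be large), stating the rule order in the skill removes the ambiguity.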

Pattern 5: Domain-specific intelligence

Use when: Your skill adds specialized knowledge beyond tool access.

Example: Financial compliance

## Payment Processing with Compliance

### Before Processing (Compliance Check)
1. Fetch transaction details via MCP
2. Apply compliance rules:
   - Check sanctions lists
   - Verify jurisdiction allowances
   - Assess risk level
3. Document compliance decision

### Processing
IF compliance passed:
  - Call payment processing MCP tool
  - Apply appropriate fraud checks
  - Process transaction
ELSE:
  - Flag for review
  - Create compliance case

### Audit Trail
- Log all compliance checks
- Record processing decisions
- Generate audit report

Key techniques

  • Domain expertise embedded in logic
  • Compliance before action
  • Comprehensive documentation
  • Clear governance
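
A minimal sketch of "compliance before action": every check and the resulting decision are logged before any payment call is made. The sanctions list, allowed jurisdictions, amount-based risk rule, field names, and `pay` callable are toy placeholders rather than real compliance rules, and fraud checks and case creation are left out for brevity.

```python
from dataclasses import dataclass

# Hypothetical rule data for illustration only.
SANCTIONED_PAYEES = {"blocked-corp"}
ALLOWED_JURISDICTIONS = {"US", "GB"}
RISK_LIMIT = 10_000


@dataclass(frozen=True)
class Transaction:
    tx_id: str
    payee: str
    jurisdiction: str
    amount: int


def handle(tx, pay, audit):
    checks = {
        "sanctions": tx.payee not in SANCTIONED_PAYEES,
        "jurisdiction": tx.jurisdiction in ALLOWED_JURISDICTIONS,
        "risk": tx.amount <= RISK_LIMIT,
    }
    for check, passed in checks.items():
        audit.append((tx.tx_id, check, passed))  # log every check, pass or fail

    decision = "process" if all(checks.values()) else "flag_for_review"
    audit.append((tx.tx_id, "decision", decision))  # document before acting

    if decision == "process":
        pay(tx)  # stand-in for the payment processing MCP tool
    return decision


audit_log, paid = [], []
print(handle(Transaction("t1", "acme", "US", 500), paid.append, audit_log))
# process
print(handle(Transaction("t2", "blocked-corp", "US", 500), paid.append, audit_log))
# flag_for_review
```

All checks run even when an earlier one fails, so a reviewer sees the full picture in the audit trail.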

Troubleshooting

Skill won't upload

Error: "Could not find SKILL.md in uploaded folder"

Cause: File not named exactly SKILL.md

Solution

  • Rename the file to SKILL.md (case-sensitive)
  • Verify by running ls -la in the skill folder; the output should list SKILL.md
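
If you prefer a scripted check, compare against the directory listing: on a case-insensitive filesystem, a plain existence test for SKILL.md also succeeds for skill.md. The `check_skill_file` helper below is a hypothetical sketch of that approach.

```python
import os
import tempfile


def check_skill_file(folder):
    """Hypothetical helper: compare stored file names so case is checked exactly."""
    entries = os.listdir(folder)
    if "SKILL.md" in entries:
        return "ok"
    near_misses = [e for e in entries if e.lower() == "skill.md"]
    if near_misses:
        return f"rename {near_misses[0]} to SKILL.md"
    return "SKILL.md is missing"


# Demo with a wrongly cased file in a throwaway folder.
with tempfile.TemporaryDirectory() as folder:
    open(os.path.join(folder, "skill.md"), "w").close()
    status = check_skill_file(folder)
print(status)  # rename skill.md to SKILL.md
```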

Error: "Invalid frontmatter"

Cause: YAML formatting issue

Common mistakes:

# Wrong - missing delimiters
name: my-skill
description: Does things

# Wrong - unclosed quotes
---
name: my-skill
description: "Does things
---

# Correct
---
name: my-skill
description: Does things
---
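
Both mistakes can be caught before upload. The hypothetical `frontmatter_errors` function below is a rough pre-check, not the uploader's validator or a YAML parser: it assumes each value sits on one line with no trailing comment.

```python
def frontmatter_errors(text):
    """Hypothetical pre-check for missing delimiters and unclosed quotes."""
    lines = [line.strip() for line in text.splitlines()]
    if not lines or lines[0] != "---":
        return ["missing opening --- delimiter"]
    if "---" not in lines[1:]:
        return ["missing closing --- delimiter"]

    errors = []
    for line in lines[1:lines.index("---", 1)]:
        key, _, value = line.partition(":")
        value = value.strip()
        # Assumes single-line values: an opening quote must be matched at the end.
        if value[:1] in ('"', "'") and (len(value) < 2 or value[-1] != value[0]):
            errors.append(f"unclosed quote in {key}")
    return errors


print(frontmatter_errors("name: my-skill\ndescription: Does things"))
# ['missing opening --- delimiter']
print(frontmatter_errors('---\nname: my-skill\ndescription: "Does things\n---'))
# ['unclosed quote in description']
print(frontmatter_errors("---\nname: my-skill\ndescription: Does things\n---"))
# []
```

For anything beyond these two cases, run the frontmatter through a real YAML parser.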

Error: "Invalid skill name"

Cause: Name has spaces or capitals

# Wrong
name: My Cool Skill

# Correct
name: my-cool-skill
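
A small sketch for checking and repairing names, assuming the valid form is lowercase letters and digits joined by single hyphens. That pattern is inferred from the example, both function names are hypothetical, and the uploader may enforce further rules.

```python
import re

# Assumed format: lowercase alphanumeric words joined by single hyphens.
KEBAB_CASE = re.compile(r"[a-z0-9]+(?:-[a-z0-9]+)*")


def is_valid_name(name):
    return KEBAB_CASE.fullmatch(name) is not None


def to_valid_name(name):
    # Lowercase, collapse other characters into hyphens, trim hyphens at the ends.
    return re.sub(r"[^a-z0-9]+", "-", name.lower()).strip("-")


print(is_valid_name("My Cool Skill"))  # False
print(to_valid_name("My Cool Skill"))  # my-cool-skill
```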

Skill doesn't trigger

Symptom: Skill never loads automatically

Fix

Revise your description field. See The Description Field for good/bad examples.

Quick checklist

  • Is it too generic? ("Helps with projects" won't work)
  • Does it include trigger phrases users would actually say?
  • Does it mention relevant file types if applicable?
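
The checklist can be turned into a rough lint. This sketch does not model how Claude selects skills; it only does substring matching against phrases and file types you supply. The function name, the sample phrase and file type, and the eight-word cutoff used as a proxy for "too generic" are assumptions.

```python
def review_description(description, phrases, file_types=(), min_words=8):
    """Hypothetical lint; min_words is an assumed proxy for 'too generic'."""
    text = description.lower()
    notes = []
    if len(text.split()) < min_words:
        notes.append("possibly too generic")
    notes += [f"missing trigger phrase: {p}" for p in phrases if p.lower() not in text]
    notes += [f"missing file type: {t}" for t in file_types if t.lower() not in text]
    return notes


for note in review_description("Helps with projects", ["sprint planning"], ["CSV"]):
    print(note)
# possibly too generic
# missing trigger phrase: sprint planning
# missing file type: CSV
```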

Debugging approach

Ask Claude: "When would you use the [skill name] skill?" Claude will quote the description back. Adjust based on what's missing.

Skill triggers too often

Symptom: Skill loads for unrelated queries

Solutions

  1. Add negative triggers
description: Advanced data analysis for CSV files. Use for statistical modeling, regression, clustering. Do NOT use for simple data exploration (use data-viz skill instead).

  2. Be more specific
# Too broad
description: Processes documents

# More specific
description: Processes PDF legal documents for contract review

  3. Clarify scope
description: PayFlow payment processing for e-commerce. Use specifically for online payment workflows, not for general financial queries.
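
Narrowing a description can overshoot and stop the skill from loading when it should. One way to watch for both failures is to try a fixed set of queries by hand after each edit and tally the results, as in this sketch. The queries and the observed values are hypothetical placeholders for your own notes on the PayFlow example.

```python
# Hypothetical notes: (query, should the skill load?, did it load?)
observations = [
    ("Set up online checkout payments", True, True),
    ("Refund an e-commerce order", True, False),
    ("Explain compound interest", False, True),
    ("Draft a budget for next year", False, False),
]


def summarize(rows):
    """Split mismatches into over-triggering and under-triggering queries."""
    return {
        "over": [query for query, should, did in rows if did and not should],
        "under": [query for query, should, did in rows if should and not did],
    }


print(summarize(observations))
# {'over': ['Explain compound interest'], 'under': ['Refund an e-commerce order']}
```

Queries under "over" suggest negative triggers to add; queries under "under" suggest trigger phrases the description lacks.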

MCP connection issues

Symptom: Skill loads but MCP calls fail

Checklist

  1. Verify MCP server is connected
    • Claude.ai: Settings > Extensions > [Your Service]
    • Should show "Connected" status
  2. Check authentication
    • API keys valid and not expired
    • Proper permissions/scopes granted
    • OAuth tokens refreshed
  3. Test MCP independently
    • Ask Claude to call the MCP directly (without the skill)
    • For example: "Use [Service] MCP to fetch my projects"
    • If this fails, the issue is the MCP, not the skill
  4. Verify tool names
    • Skill references correct MCP tool names
    • Check MCP server documentation
    • Tool names are case-sensitive
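
The tool-name check is easy to automate. This sketch assumes the skill references tools in the "Call MCP tool:" style used in Pattern 1 and that you copy the server's tool names from its documentation; the helper, the sample text, and the sample tool set are hypothetical.

```python
import re


def find_bad_tool_names(skill_text, server_tools):
    """Map each unknown tool name to a case-insensitive match, or None."""
    # Assumed reference style: Call MCP tool: `tool_name`
    used = re.findall(r"Call MCP tool: `([^`]+)`", skill_text)
    by_lowercase = {tool.lower(): tool for tool in server_tools}
    return {
        name: by_lowercase.get(name.lower())
        for name in used
        if name not in server_tools  # exact, case-sensitive comparison
    }


skill_text = """Call MCP tool: `Create_Customer`
Call MCP tool: `create_subscription`
Call MCP tool: `send_mail`"""
server_tools = {"create_customer", "create_subscription", "send_email"}

print(find_bad_tool_names(skill_text, server_tools))
# {'Create_Customer': 'create_customer', 'send_mail': None}
```

A suggested match points to a casing error; None means the server list has no tool by that name.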

Instructions not followed

Symptom: Skill loads but Claude doesn't follow instructions

Common causes

  1. Instructions too verbose
    • Keep instructions concise
    • Use bullet points and numbered lists
    • Move detailed reference to separate files
  2. Instructions buried
    • Put critical instructions at the top
    • Use ## Important or ## Critical headers
    • Repeat key points if needed
  3. Ambiguous language
# Bad
Make sure to validate things properly

# Good
CRITICAL: Before calling create_project, verify:
- Project name is non-empty
- At least one team member assigned
- Start date is not in the past

Advanced technique: For critical validations, consider bundling a script that performs the checks programmatically rather than relying on natural-language instructions. Code is deterministic; language interpretation isn't. See the Office skills for examples of this pattern.

  1. Model "laziness" Add explicit encouragement:
## Performance Notes
- Take your time to do this thoroughly
- Quality is more important than speed
- Do not skip validation steps

Note: This encouragement is more effective in user prompts than in SKILL.md.
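
Returning to the advanced technique of bundling a validation script: the three create_project checks from the "Good" example could be written as the sketch below. The function name, its parameters, and the error messages are hypothetical.

```python
from datetime import date


def validate_project(name, members, start, today=None):
    """Hypothetical pre-check for create_project; an empty list means it passed."""
    today = today or date.today()  # injectable so the result is reproducible
    errors = []
    if not name.strip():
        errors.append("project name is empty")
    if not members:
        errors.append("no team member assigned")
    if start < today:
        errors.append("start date is in the past")
    return errors


print(validate_project("  ", [], date(2024, 1, 1), today=date(2024, 6, 1)))
# ['project name is empty', 'no team member assigned', 'start date is in the past']
```

With this saved under scripts/, SKILL.md only needs to tell Claude to run it and call create_project when no errors come back.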

Large context issues

Symptom: Skill seems slow or response quality degrades

Causes

  • Skill content too large
  • Too many skills enabled simultaneously
  • All content loaded up front instead of through progressive disclosure

Solutions

  1. Optimize SKILL.md size
    • Move detailed docs to references/
    • Link to references instead of inlining them
    • Keep SKILL.md under 5,000 words
  2. Reduce enabled skills
    • Review your setup if more than 20-50 skills are enabled simultaneously
    • Enable skills selectively
    • Consider skill "packs" for related capabilities
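
Both numbers are easy to measure locally. This sketch assumes each skill lives in its own subfolder of one root directory and counts whitespace-separated words; the helper and folder names are hypothetical. It counts skills on disk, which may differ from the number actually enabled.

```python
import tempfile
from pathlib import Path

WORD_LIMIT = 5_000  # keep SKILL.md under this many words


def audit_skills(root):
    """Return (number of skills found, {skill: word count} for oversized files)."""
    files = sorted(Path(root).glob("*/SKILL.md"))  # assumed layout: root/<skill>/SKILL.md
    counts = {f.parent.name: len(f.read_text(encoding="utf-8").split()) for f in files}
    oversized = {skill: n for skill, n in counts.items() if n >= WORD_LIMIT}
    return len(files), oversized


# Demo with two hypothetical skills in a throwaway directory.
with tempfile.TemporaryDirectory() as root:
    for skill, words in [("small-skill", 100), ("big-skill", 6_000)]:
        folder = Path(root, skill)
        folder.mkdir()
        (folder / "SKILL.md").write_text("word " * words, encoding="utf-8")
    report = audit_skills(root)
print(report)  # (2, {'big-skill': 6000})
```

Skills listed as oversized are the first candidates for moving detail into references/.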