Chapter 03

Planning and design

Start with use cases

Before writing any code, identify 2-3 concrete use cases your skill should enable.

Good use case definition

Use Case: Project Sprint Planning
Trigger: User says "help me plan this sprint" or "create sprint tasks"
Steps:
1. Fetch current project status from Linear (via MCP)
2. Analyze team velocity and capacity
3. Suggest task prioritization
4. Create tasks in Linear with proper labels and estimates
Result: Fully planned sprint with tasks created
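
A use case is concrete enough when you can picture the logic behind each step. Here is a minimal sketch of steps 2 and 3, assuming velocity is the mean of past sprint points and a lower priority number means more urgent. The function name, task fields, and sample values are hypothetical and do not reflect Linear's data model.

```python
from statistics import mean


def plan_sprint(past_points, backlog, availability=1.0):
    """Return the titles of tasks that fit the next sprint (hypothetical helper)."""
    # Assumption: capacity = average completed points scaled by availability.
    capacity = mean(past_points) * availability
    selected, used = [], 0
    # Assumption: a lower priority number means more urgent.
    for task in sorted(backlog, key=lambda t: t["priority"]):
        # Greedy fill: skip any task that would exceed capacity.
        if used + task["estimate"] <= capacity:
            selected.append(task["title"])
            used += task["estimate"]
    return selected


# Placeholder data standing in for what step 1 would fetch.
backlog = [
    {"title": "Export report", "priority": 3, "estimate": 8},
    {"title": "Fix login bug", "priority": 1, "estimate": 5},
    {"title": "Add search", "priority": 2, "estimate": 13},
]
print(plan_sprint([20, 22, 18], backlog))  # ['Fix login bug', 'Add search']
```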

Ask yourself

  • What does a user want to accomplish?
  • What multi-step workflows does this require?
  • Which tools are needed (built-in or MCP)?
  • What domain knowledge or best practices should be embedded?

Common skill use case categories

At Anthropic, we've observed three common use cases:

Category 1: Document & asset creation

Used for: Creating consistent, high-quality output such as documents, presentations, apps, designs, and code.

Real example: frontend-design skill (opens in new tab) (also see skills for docx, pptx, xlsx, and ppt (opens in new tab))

"Create distinctive, production-grade frontend interfaces with high design quality. Use when building web components, pages, artifacts, posters, or applications."

Key techniques

  • Embedded style guides and brand standards
  • Template structures for consistent output
  • Quality checklists before finalizing
  • No external tools required (uses Claude's built-in capabilities)
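
A quality checklist can be written as prose or bundled as a small script. This sketch shows the script form, assuming the output is Markdown with "##" section headings. The section names and placeholder strings are hypothetical; substitute those from your own template.

```python
import re

# Hypothetical template sections and leftover-placeholder markers.
REQUIRED_SECTIONS = ["Summary", "Findings", "Next steps"]
PLACEHOLDERS = ["TODO", "lorem ipsum"]


def checklist(markdown):
    """Return a list of problems; an empty list means the draft passes."""
    # Collect the text of every level-2 heading.
    headings = re.findall(r"^##[ \t]+(.+?)[ \t]*$", markdown, flags=re.MULTILINE)
    problems = [f"missing section: {s}" for s in REQUIRED_SECTIONS if s not in headings]
    # Case-insensitive scan for unfinished text.
    lowered = markdown.lower()
    problems += [f"placeholder text: {p}" for p in PLACEHOLDERS if p.lower() in lowered]
    return problems


draft = "## Summary\nDone.\n\n## Findings\nTODO\n"
print(checklist(draft))  # ['missing section: Next steps', 'placeholder text: TODO']
```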

Category 2: Workflow automation

Used for: Multi-step processes that benefit from consistent methodology, including coordination across multiple MCP servers.

Real example: skill-creator skill

"Interactive guide for creating new skills. Walks the user through use case definition, frontmatter generation, instruction writing, and validation."

Key techniques

  • Step-by-step workflow with validation gates
  • Templates for common structures
  • Built-in review and improvement suggestions
  • Iterative refinement loops
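
Validation gates and refinement loops combine into one control flow: run a step, check it, and repeat it until the check passes. In a skill you would usually describe this in prose, but the sketch below makes the pattern explicit. All names, steps, and the three-attempt limit are assumptions, not how skill-creator is implemented.

```python
def run_workflow(steps, state, max_attempts=3):
    """Run (name, action, gate) steps in order; max_attempts is an assumed limit."""
    for name, action, gate in steps:
        for _ in range(max_attempts):
            state = action(state)  # each attempt refines the previous result
            if gate(state):
                break  # gate passed, move to the next step
        else:
            # The loop ran out of attempts without passing the gate.
            raise RuntimeError(f"gate failed for step: {name}")
    return state


# Hypothetical actions for a skill-authoring workflow.
def normalize_name(s):
    return {**s, "name": s["name"].strip().lower().replace(" ", "-")}


def add_trigger(s):
    next_phrase = s["candidates"][len(s["triggers"])]
    return {**s, "triggers": s["triggers"] + [next_phrase]}


steps = [
    ("name", normalize_name, lambda s: " " not in s["name"]),
    ("triggers", add_trigger, lambda s: len(s["triggers"]) >= 2),
]
start = {
    "name": "Sprint Planner",
    "triggers": [],
    "candidates": ["help me plan this sprint", "create sprint tasks"],
}
result = run_workflow(steps, start)
print(result["name"], len(result["triggers"]))  # sprint-planner 2
```

Failing loudly at a gate keeps a bad intermediate result from reaching later steps.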

Category 3: MCP enhancement

Used for: Adding workflow guidance on top of the tool access an MCP server provides.

Real example: sentry-code-review skill (from Sentry)

"Automatically analyzes and fixes detected bugs in GitHub Pull Requests using Sentry's error monitoring data via their MCP server."

Key techniques

  • Coordinates multiple MCP calls in sequence
  • Embeds domain expertise
  • Provides context users would otherwise need to specify
  • Handles common MCP errors
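
The sketch below shows sequencing and error handling together: the output of one call feeds the next, and transient failures are retried with exponential backoff. The call_tool function, the tool names, and the response fields are hypothetical stand-ins, not Sentry's MCP API or an MCP SDK.

```python
import time


def call_with_retry(call_tool, name, args, retries=2, delay=0.01):
    """Retry on ConnectionError, doubling the wait after each failure."""
    for attempt in range(retries + 1):
        try:
            return call_tool(name, args)
        except ConnectionError:
            if attempt == retries:
                raise  # out of retries, surface the error
            time.sleep(delay * 2 ** attempt)


def most_frequent_issue(call_tool, project):
    # Call 1: list issues (hypothetical tool name).
    issues = call_with_retry(call_tool, "list_issues", {"project": project})
    if not issues:
        return None
    # Embedded domain rule (assumed): look at the most frequent error first.
    worst = max(issues, key=lambda issue: issue["count"])
    # Call 2 uses the result of call 1 (hypothetical tool name).
    return call_with_retry(call_tool, "get_issue", {"id": worst["id"]})


calls = []


def fake_tool(name, args):
    """Stub server that refuses the first connection."""
    calls.append(name)
    if len(calls) == 1:
        raise ConnectionError("Connection refused")
    if name == "list_issues":
        return [{"id": 1, "count": 4}, {"id": 2, "count": 9}]
    return {"id": args["id"]}


issue = most_frequent_issue(fake_tool, "demo")
print(issue)  # {'id': 2}
```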

Define success criteria

How will you know your skill is working?

The metrics below are aspirational targets: rough benchmarks rather than precise thresholds. Aim for rigor, but accept that some of the assessment will be vibes-based. We are actively developing more robust measurement guidance and tooling.

Quantitative metrics

  • Skill triggers on 90% of relevant queries
    • How to measure: Run 10-20 test queries that should trigger your skill. Track how many times it loads automatically vs. requires explicit invocation.
  • Workflow completes in X tool calls (a target you set for the task)
    • How to measure: Compare the same task with and without the skill enabled. Count tool calls and total tokens consumed.
  • 0 failed API calls per workflow
    • How to measure: Monitor MCP server logs during test runs. Track retry rates and error codes.
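
These three metrics can be tallied from a simple log of test runs. A minimal sketch, assuming you record one entry per query by hand or from logs; the field names are hypothetical and the numbers are placeholders, not real measurements.

```python
def summarize(runs):
    """Aggregate per-query records (hypothetical fields) into the three metrics."""
    n = len(runs)
    return {
        # Share of queries where the skill loaded without explicit invocation.
        "trigger_rate": sum(r["auto_triggered"] for r in runs) / n,
        "mean_tool_calls": sum(r["tool_calls"] for r in runs) / n,
        "failed_calls": sum(r["failed_calls"] for r in runs),
    }


# Placeholder data: 10 queries, one of which needed explicit invocation.
runs = [{"auto_triggered": True, "tool_calls": 4, "failed_calls": 0}] * 9
runs.append({"auto_triggered": False, "tool_calls": 14, "failed_calls": 1})

print(summarize(runs))
# {'trigger_rate': 0.9, 'mean_tool_calls': 5.0, 'failed_calls': 1}
```

With 10-20 queries, a single miss moves the trigger rate by 5-10 percentage points, so treat small differences between runs as noise.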

Qualitative metrics

  • Users don't need to prompt Claude about next steps
    • How to assess: During testing, note how often you need to redirect or clarify. Ask beta users for feedback.
  • Workflows complete without user correction
    • How to assess: Run the same request 3-5 times. Compare outputs for structural consistency and quality.
  • Consistent results across sessions
    • How to assess: Can a new user accomplish the task on first try with minimal guidance?
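
The structural part of the 3-5 run comparison can be roughly automated. This sketch assumes the outputs are Markdown and uses the sequence of headings as a proxy for structure; the helper names are hypothetical. Quality still needs a human read.

```python
from collections import Counter


def outline(markdown):
    # Assumption: the ordered headings approximate the document's structure.
    return tuple(line.strip() for line in markdown.splitlines() if line.startswith("#"))


def consistency(outputs):
    """Fraction of outputs that share the most common outline."""
    counts = Counter(outline(text) for text in outputs)
    return counts.most_common(1)[0][1] / len(outputs)


# Placeholder outputs: three share an outline, one omits a section.
outputs = [
    "# Plan\nA\n## Tasks\nx",
    "# Plan\nB\n## Tasks\ny",
    "# Plan\nC\n## Tasks\nz",
    "# Plan\nD",
]
print(consistency(outputs))  # 0.75
```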

Technical requirements

File structure

your-skill-name/
├── SKILL.md              # Required - main skill file
├── scripts/              # Optional - executable code
│   ├── process_data.py   # Example
│   └── validate.sh       # Example
├── references/           # Optional - documentation
│   ├── api-guide.md      # Example
│   └── examples/         # Example
└── assets/               # Optional - templates, etc.
    └── report-template.md # Example
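
If you create skills often, a short script can generate this layout. A minimal sketch; the scaffold function is hypothetical, and it creates all three optional folders even though only SKILL.md is required.

```python
import tempfile
from pathlib import Path


def scaffold(parent, name):
    """Create the skill layout under parent (hypothetical helper)."""
    root = Path(parent) / name
    root.mkdir()  # raises FileExistsError instead of overwriting a skill
    for folder in ("scripts", "references", "assets"):
        (root / folder).mkdir()
    # Starter frontmatter with a placeholder description to replace.
    (root / "SKILL.md").write_text(
        f"---\nname: {name}\n"
        "description: What it does. Use when user asks to [specific phrases].\n"
        "---\n",
        encoding="utf-8",
    )
    return root


with tempfile.TemporaryDirectory() as tmp:
    created = sorted(p.name for p in scaffold(tmp, "your-skill-name").iterdir())
print(created)  # ['SKILL.md', 'assets', 'references', 'scripts']
```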

Critical rules

SKILL.md naming

  • Must be exactly SKILL.md (case-sensitive)
  • No variations accepted (SKILL.MD, skill.md, etc.)

Skill folder naming

  • Use kebab-case: notion-project-setup ✅
  • No spaces: Notion Project Setup ❌
  • No underscores: notion_project_setup ❌
  • No capitals: NotionProjectSetup ❌

No README.md

  • Don't include a README.md inside your skill folder
  • All documentation goes in SKILL.md or references/
  • Note: when distributing via GitHub, you'll still want a repo-level README for human readers (see Distribution and Sharing)
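
These rules are easy to check before you upload. A minimal sketch, assuming kebab-case means lowercase letters and digits joined by single hyphens; check_folder is a hypothetical helper, not an official validator.

```python
import re
import tempfile
from pathlib import Path

# Assumed definition of kebab-case.
KEBAB = re.compile(r"[a-z0-9]+(-[a-z0-9]+)*")


def check_folder(path):
    """Return violations of the naming and README rules."""
    path = Path(path)
    # Compare listed names so the check stays case-sensitive on any filesystem.
    entries = {p.name for p in path.iterdir()}
    errors = []
    if not KEBAB.fullmatch(path.name):
        errors.append("folder name must be kebab-case")
    if "SKILL.md" not in entries:
        errors.append("missing SKILL.md (case-sensitive)")
    if "README.md" in entries:
        errors.append("remove README.md from the skill folder")
    return errors


with tempfile.TemporaryDirectory() as tmp:
    folder = Path(tmp) / "notion_project_setup"
    folder.mkdir()
    (folder / "skill.md").touch()  # wrong case on purpose
    problems = check_folder(folder)
print(problems)
# ['folder name must be kebab-case', 'missing SKILL.md (case-sensitive)']
```

The script inspects the directory listing because an existence check on a case-insensitive filesystem would accept skill.md as SKILL.md.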

YAML frontmatter: the most important part

The YAML frontmatter is how Claude decides whether to load your skill. Get this right.

Minimal required format

---
name: your-skill-name
description: What it does. Use when user asks to [specific phrases].
---

That's all you need to start.
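
The two --- lines mark where the frontmatter starts and ends. This sketch separates it from the body so you can confirm both delimiters are present. It is a hypothetical helper that handles only flat "key: value" lines; use a real YAML parser for nested or multi-line values.

```python
def split_skill(text):
    """Return (fields, body); assumes flat, single-line frontmatter values."""
    lines = text.splitlines()
    if not lines or lines[0] != "---":
        raise ValueError("SKILL.md must start with ---")
    try:
        end = lines.index("---", 1)  # first closing delimiter
    except ValueError:
        raise ValueError("missing closing ---") from None
    fields = {}
    for line in lines[1:end]:
        key, sep, value = line.partition(":")  # split on the first colon only
        if sep:
            fields[key.strip()] = value.strip()
    return fields, "\n".join(lines[end + 1:])


sample = "---\nname: your-skill-name\ndescription: What it does.\n---\n# Title"
fields, body = split_skill(sample)
print(fields["name"], body)  # your-skill-name # Title
```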

Field requirements

name (required)

  • kebab-case only
  • No spaces or capitals
  • Should match folder name

description (required)

  • MUST include BOTH:
    • What the skill does
    • When to use it (trigger conditions)
  • Under 1024 characters
  • No XML tags (< or >)
  • Include specific phrases users might say when requesting the task
  • Mention file types if relevant

license (optional)

  • Use if making skill open source
  • Common: MIT, Apache-2.0

compatibility (optional)

  • 1-500 characters
  • States environment requirements, such as intended product, required system packages, or network access

metadata (optional)

  • Any custom key-value pairs
  • Suggested: author, version, mcp-server

Example:

metadata:
  author: ProjectHub
  version: 1.0.0
  mcp-server: projecthub
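
The mechanical field requirements can be checked in a few lines. A minimal sketch, assuming the frontmatter is already parsed into a dictionary; check_fields and the kebab-case pattern are assumptions. Whether the description really covers both "what" and "when" still needs a human check.

```python
import re

# Assumed definition of kebab-case.
KEBAB = re.compile(r"[a-z0-9]+(-[a-z0-9]+)*")


def check_fields(fm, folder_name):
    """Return violations of the field requirements (hypothetical helper)."""
    errors = []
    name = fm.get("name", "")
    if not KEBAB.fullmatch(name):
        errors.append("name must be kebab-case")
    if name != folder_name:
        errors.append("name should match folder name")
    description = fm.get("description", "")
    if not 0 < len(description) < 1024:
        errors.append("description is required and must be under 1024 characters")
    if "<" in description or ">" in description:
        errors.append("description must not contain < or >")
    # Optional field: validate only when present.
    if "compatibility" in fm and not 1 <= len(fm["compatibility"]) <= 500:
        errors.append("compatibility must be 1-500 characters")
    return errors


errors = check_fields({"name": "Project_Hub", "description": "Helps."}, "project-hub")
print(errors)  # ['name must be kebab-case', 'name should match folder name']
```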

Security restrictions

Forbidden in frontmatter

  • XML angle brackets (< >)
  • "claude" or "anthropic" in the skill name (reserved)

Why: Frontmatter appears in Claude's system prompt, so malicious content there could inject instructions.
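
Because the bracket rule covers the whole frontmatter, a check should also look inside nested fields such as metadata. A minimal sketch, assuming parsed frontmatter and a case-insensitive substring match for reserved words; the helpers are hypothetical and catch only these two rules, not prompt injection in general.

```python
RESERVED = ("claude", "anthropic")


def iter_strings(value):
    """Yield every key and scalar in a nested structure as a string."""
    if isinstance(value, dict):
        for key, item in value.items():
            yield str(key)
            yield from iter_strings(item)
    elif isinstance(value, list):
        for item in value:
            yield from iter_strings(item)
    else:
        yield str(value)


def security_errors(fm):
    errors = []
    if any("<" in s or ">" in s for s in iter_strings(fm)):
        errors.append("angle brackets in frontmatter")
    # Assumption: reserved words are matched anywhere in the name, ignoring case.
    if any(word in fm.get("name", "").lower() for word in RESERVED):
        errors.append("reserved word in name")
    return errors


fm = {"name": "claude-helper", "metadata": {"author": "<b>me</b>"}}
print(security_errors(fm))  # ['angle brackets in frontmatter', 'reserved word in name']
```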

Writing effective skills

The description field

According to Anthropic's engineering blog: "This metadata...provides just enough information for Claude to know when each skill should be used without loading all of it into context." This is the first level of progressive disclosure.

Structure

[What it does] + [When to use it] + [Key capabilities]
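
One way to make sure no part is skipped is to assemble the description from its three pieces. A minimal sketch; build_description and the "Use when user says" and "Handles" wording are assumptions, not a required format.

```python
def build_description(what, triggers, capabilities=()):
    """Join what + when + capabilities (hypothetical helper, assumed wording)."""
    if not triggers:
        raise ValueError("at least one trigger phrase is required")
    quoted = ", ".join(f'"{phrase}"' for phrase in triggers)
    parts = [what.rstrip(".") + ".", f"Use when user says {quoted}."]
    if capabilities:
        parts.append("Handles " + ", ".join(capabilities) + ".")
    text = " ".join(parts)
    if len(text) >= 1024:  # descriptions must stay under 1024 characters
        raise ValueError("description is too long")
    return text


description = build_description(
    "Manages Linear project workflows",
    ["sprint", "create tickets"],
    ["sprint planning", "task creation"],
)
print(description)
```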

Examples of good descriptions

# Good - specific and actionable
description: Analyzes Figma design files and generates developer handoff documentation. Use when user uploads .fig files, asks for "design specs", "component documentation", or "design-to-code handoff".

# Good - includes trigger phrases
description: Manages Linear project workflows including sprint planning, task creation, and status tracking. Use when user mentions "sprint", "Linear tasks", "project planning", or asks to "create tickets".

# Good - clear value proposition
description: End-to-end customer onboarding workflow for PayFlow. Handles account creation, payment setup, and subscription management. Use when user says "onboard new customer", "set up subscription", or "create PayFlow account".

Examples of bad descriptions

# Too vague
description: Helps with projects.

# Missing triggers
description: Creates sophisticated multi-page documentation systems.

# Too technical, no user triggers
description: Implements the Project entity model with hierarchical relationships.
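
The good examples all contain "Use when" plus quoted phrases, and the bad ones contain neither. A rough linter can flag that pattern. This is a heuristic sketch: the five-word threshold is an arbitrary assumption, and passing it does not guarantee the skill will trigger.

```python
import re


def lint_description(text, min_words=5):
    """Flag common weaknesses; min_words is an assumed threshold."""
    warnings = []
    if len(text.split()) < min_words:
        warnings.append("too vague")
    if "use when" not in text.lower():
        warnings.append("missing trigger clause")
    # Look for at least one phrase in straight double quotes.
    if not re.search(r'"[^"]+"', text):
        warnings.append("no quoted user phrases")
    return warnings


print(lint_description("Helps with projects."))
# ['too vague', 'missing trigger clause', 'no quoted user phrases']
print(lint_description('Manages Linear workflows. Use when user mentions "sprint".'))
# []
```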

Writing the main instructions

After the frontmatter, write the actual instructions in Markdown.

Recommended structure

Adapt this template for your skill. Replace bracketed sections with your specific content.

---
name: your-skill
description: [...]
---

# Your Skill Name

## Instructions

### Step 1: [First Major Step]
Clear explanation of what happens.

Example:
```bash
python scripts/fetch_data.py --project-id PROJECT_ID
```
Expected output: [describe what success looks like]

(Add more steps as needed)

## Examples

### Example 1: [common scenario]
User says: "Set up a new marketing campaign"

Actions:
1. Fetch existing campaigns via MCP
2. Create new campaign with provided parameters

Result: Campaign created with confirmation link

(Add more examples as needed)

## Troubleshooting

### Error: [Common error message]
Cause: [Why it happens]
Solution: [How to fix]

(Add more error cases as needed)

Best practices for instructions

Be specific and actionable

✅ Good:

Run `python scripts/validate.py --input {filename}` to check data format.
If validation fails, common issues include:
- Missing required fields (add them to the CSV)
- Invalid date formats (use YYYY-MM-DD)

❌ Bad:

Validate the data before proceeding.
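
The good instruction works because the script it names reports errors Claude can act on. Here is one possible shape for scripts/validate.py, covering the two issues listed above. The column names and messages are hypothetical.

```python
import argparse
import csv
import tempfile
from datetime import datetime
from pathlib import Path

# Hypothetical column names.
REQUIRED = ["id", "name", "due_date"]
DATE_FIELDS = ["due_date"]


def is_valid_date(value):
    try:
        parsed = datetime.strptime(value, "%Y-%m-%d")
    except ValueError:
        return False
    # strptime accepts unpadded values like 2024-3-1, so compare the round trip.
    return parsed.date().isoformat() == value


def validate(path):
    errors = []
    with open(path, newline="", encoding="utf-8") as f:
        # Start at 2 because row 1 is the header.
        for row_num, row in enumerate(csv.DictReader(f), start=2):
            for field in REQUIRED:
                if not (row.get(field) or "").strip():
                    errors.append(f"row {row_num}: missing {field}")
            for field in DATE_FIELDS:
                value = (row.get(field) or "").strip()
                if value and not is_valid_date(value):
                    errors.append(f"row {row_num}: {field} must be YYYY-MM-DD")
    return errors


def main(argv=None):
    parser = argparse.ArgumentParser()
    parser.add_argument("--input", required=True)
    errors = validate(parser.parse_args(argv).input)
    print("\n".join(errors) or "OK")
    return 1 if errors else 0  # intended as the process exit code


# Demo on a temporary file; prints two errors for row 3.
with tempfile.TemporaryDirectory() as tmp:
    sample = Path(tmp) / "tasks.csv"
    sample.write_text(
        "id,name,due_date\n1,Audit,2024-03-01\n2,,03/01/2024\n", encoding="utf-8"
    )
    status = main(["--input", str(sample)])
```

To use it as a script, replace the demo with a call to sys.exit(main()) (after importing sys) so that a failed validation returns a nonzero exit code.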

Include error handling

## Common Issues

### MCP Connection Failed
If you see "Connection refused":
1. Verify MCP server is running: Check Settings > Extensions
2. Confirm API key is valid
3. Try reconnecting: Settings > Extensions > [Your Service] > Reconnect

Reference bundled resources clearly

Before writing queries, consult `references/api-patterns.md` for:
- Rate limiting guidance
- Pagination patterns
- Error codes and handling
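
A reference only helps if the path resolves. This sketch finds bundled paths mentioned in SKILL.md that do not exist on disk, assuming they are written relative to the skill folder; the helper and its pattern are hypothetical.

```python
import re
import tempfile
from pathlib import Path

# Assumption: bundled paths start with one of these folders and have no spaces.
BUNDLED = re.compile(r"\b(?:references|scripts|assets)/[\w/.-]*\w")


def broken_references(root):
    """Return mentioned paths that are missing from the skill folder."""
    root = Path(root)
    text = (root / "SKILL.md").read_text(encoding="utf-8")
    return sorted(p for p in set(BUNDLED.findall(text)) if not (root / p).exists())


with tempfile.TemporaryDirectory() as tmp:
    root = Path(tmp)
    (root / "references").mkdir()
    (root / "references" / "api-patterns.md").touch()
    (root / "SKILL.md").write_text(
        "Consult references/api-patterns.md, then run scripts/validate.py.",
        encoding="utf-8",
    )
    missing = broken_references(root)
print(missing)  # ['scripts/validate.py']
```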

Use progressive disclosure

Keep SKILL.md focused on core instructions. Move detailed documentation to references/ and link to it. (See Core Design Principles for how the three-level system works.)
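
To see whether detail is sitting at the right level, compare the size of the frontmatter, the SKILL.md body, and the reference files. A minimal sketch that uses word count as a rough stand-in for tokens; words_by_level is hypothetical and assumes no frontmatter value contains "---".

```python
import tempfile
from pathlib import Path


def words_by_level(root):
    """Count words in frontmatter, body, and references/ (hypothetical helper)."""
    root = Path(root)
    text = (root / "SKILL.md").read_text(encoding="utf-8")
    # Assumption: the first two "---" occurrences delimit the frontmatter.
    _, frontmatter, body = text.split("---", 2)
    reference_words = sum(
        len(p.read_text(encoding="utf-8").split())
        for p in (root / "references").rglob("*.md")
    )
    return {
        "frontmatter": len(frontmatter.split()),
        "body": len(body.split()),
        "references": reference_words,
    }


with tempfile.TemporaryDirectory() as tmp:
    root = Path(tmp)
    (root / "references").mkdir()
    (root / "references" / "guide.md").write_text("word " * 300, encoding="utf-8")
    (root / "SKILL.md").write_text(
        "---\nname: demo\ndescription: Demo skill.\n---\nSee references/guide.md.\n",
        encoding="utf-8",
    )
    sizes = words_by_level(root)
print(sizes)  # {'frontmatter': 5, 'body': 2, 'references': 300}
```

A large body next to a near-empty references/ folder suggests that some detail could move out of SKILL.md.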