Chapter 07
Resources and references
If you're building your first skill, start with the Best Practices Guide, then consult the API Reference as needed.
Official documentation
Anthropic resources
- Best Practices Guide
- Skills Documentation
- API Reference
- MCP Documentation
Blog posts
- Introducing Agent Skills
- Engineering Blog: Equipping Agents for the Real World
- Skills Explained
- How to Create Skills for Claude
- Building Skills for Claude Code
- Improving Frontend Design through Skills
Example skills
Public skills repository
- GitHub: anthropics/skills
- Contains Anthropic-created skills you can customize
Tools and utilities
skill-creator skill
- Built into Claude.ai and available for Claude Code
- Generates skills from your descriptions
- Reviews existing skills and recommends improvements
- Use: "Help me build a skill using skill-creator"
Validation
- skill-creator can assess your skills
- Ask: "Review this skill and suggest improvements"
Getting support
For technical questions
- General questions: Community forums at the Claude Developers Discord
For bug reports
- GitHub Issues: anthropics/skills/issues
- Include: Skill name, error message, steps to reproduce
Reference A: Quick checklist
Use this checklist to validate your skill before and after upload. If you want a faster start, use the skill-creator skill to generate your first draft, then run through this list to make sure you haven't missed anything.
Before you start
- Identified 2-3 concrete use cases
- Identified the tools you need (built-in or MCP)
- Reviewed this guide and example skills
- Planned folder structure
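Once the folder structure is planned, a short script can create it the same way every time. This is a minimal sketch: the scaffold_skill helper and the three subfolder names are assumptions for illustration, so keep only the subfolders your use cases call for.

```python
import json
import tempfile
from pathlib import Path

# Assumed subfolder names; adjust them to your own plan.
SUBFOLDERS = ("scripts", "references", "assets")


def scaffold_skill(parent, name, description):
    """Hypothetical helper: create a skill folder with a starter SKILL.md."""
    folder = Path(parent) / name
    folder.mkdir(parents=True)  # raises FileExistsError instead of overwriting
    for sub in SUBFOLDERS:
        (folder / sub).mkdir()
    # json.dumps double-quotes the text, so a colon in it cannot break the YAML.
    quoted = json.dumps(description, ensure_ascii=False)
    (folder / "SKILL.md").write_text(
        f"---\nname: {name}\ndescription: {quoted}\n---\n\n# Instructions\n",
        encoding="utf-8",
    )
    return folder


# Demo in a throwaway directory, with a made-up skill name.
with tempfile.TemporaryDirectory() as tmp:
    skill = scaffold_skill(tmp, "weekly-report", "Drafts reports. Use when asked for a weekly summary.")
    print(sorted(p.name for p in skill.iterdir()))
    # ['SKILL.md', 'assets', 'references', 'scripts']
```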
During development
- Folder named in kebab-case
- SKILL.md file exists (exact spelling)
- YAML frontmatter has --- delimiters
- name field: kebab-case, no spaces, no capitals
- description field states WHAT the skill does and WHEN to use it
- No XML tags (< >) anywhere
- Instructions are clear and actionable
- Error handling included
- Examples provided
- References clearly linked
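The mechanical items in this list (naming, exact file spelling, delimiters, XML tags) can be checked locally. The sketch below is not an official validator: check_skill is a hypothetical helper, it assumes single-line top-level frontmatter fields, and it reads "anywhere" as anywhere in SKILL.md.

```python
import re
import tempfile
from pathlib import Path

KEBAB = re.compile(r"[a-z0-9]+(-[a-z0-9]+)*")
XML_TAG = re.compile(r"</?[A-Za-z][^<>]*>")  # heuristic match for tags such as <b>


def check_skill(folder):
    """Hypothetical helper: return a list of checklist problems."""
    folder = Path(folder).resolve()
    problems = []
    if not KEBAB.fullmatch(folder.name):
        problems.append("folder name is not kebab-case")
    # Compare listed names so a case-insensitive filesystem cannot accept skill.md.
    if "SKILL.md" not in [p.name for p in folder.iterdir()]:
        return problems + ["SKILL.md is missing (exact spelling)"]
    text = (folder / "SKILL.md").read_text(encoding="utf-8")
    if XML_TAG.search(text):
        problems.append("SKILL.md contains an XML tag")
    lines = text.splitlines()
    if not lines or lines[0] != "---" or "---" not in lines[1:]:
        return problems + ["frontmatter needs --- delimiters"]
    # Assumption: top-level fields are unindented, single-line "key: value" pairs.
    fields = {}
    for line in lines[1:lines.index("---", 1)]:
        key, sep, value = line.partition(":")
        if sep and not line.startswith((" ", "\t")):
            fields[key] = value.strip()
    if not KEBAB.fullmatch(fields.get("name", "")):
        problems.append("name is not kebab-case")
    if not fields.get("description"):
        problems.append("description is missing")
    return problems


# Demo with a made-up skill that breaks both naming rules.
with tempfile.TemporaryDirectory() as tmp:
    skill = Path(tmp) / "My_Skill"
    skill.mkdir()
    (skill / "SKILL.md").write_text(
        "---\nname: My Skill\ndescription: Demo.\n---\n", encoding="utf-8"
    )
    print(check_skill(skill))
    # ['folder name is not kebab-case', 'name is not kebab-case']
```

The remaining items, such as whether the instructions are clear and whether the description covers both WHAT and WHEN, still need a human read or a skill-creator review.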
Before upload
- Tested triggering on obvious tasks
- Tested triggering on paraphrased requests
- Verified it doesn't trigger on unrelated topics
- Functional tests pass
- Tool integration works (if applicable)
- Skill folder compressed as a .zip file
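The packaging step can be scripted so stray files stay out of the upload. This sketch assumes the archive should hold the skill folder itself at the top level; confirm that layout against the Skills Documentation. The package_skill helper and the skip list are hypothetical.

```python
import tempfile
import zipfile
from pathlib import Path

# Assumed list of files and folders to leave out of the archive.
SKIP = {".DS_Store", ".git", "__pycache__"}


def package_skill(folder, out_dir):
    """Hypothetical helper: zip a skill. out_dir should be outside the folder."""
    folder = Path(folder).resolve()
    archive = Path(out_dir) / f"{folder.name}.zip"
    with zipfile.ZipFile(archive, "w", zipfile.ZIP_DEFLATED) as zf:
        for path in sorted(folder.rglob("*")):
            # Assumption: entries keep the folder name as their first component.
            relative = path.relative_to(folder.parent)
            if path.is_file() and not SKIP.intersection(relative.parts):
                zf.write(path, relative.as_posix())
    return archive


# Demo with a made-up skill that contains one stray file.
with tempfile.TemporaryDirectory() as tmp:
    skill = Path(tmp) / "weekly-report"
    skill.mkdir()
    (skill / "SKILL.md").write_text("---\nname: weekly-report\n---\n", encoding="utf-8")
    (skill / ".DS_Store").write_bytes(b"")
    with zipfile.ZipFile(package_skill(skill, tmp)) as zf:
        print(zf.namelist())
        # ['weekly-report/SKILL.md']
```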
After upload
- Test in real conversations
- Monitor for under/over-triggering
- Collect user feedback
- Iterate on description and instructions
- Update version in metadata
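One way to monitor triggering is to note, for each prompt you try, whether the skill should have loaded and whether it did. The sketch below assumes you record those observations by hand; the Observation type, the triage helper, and the sample prompts are all made up for illustration.

```python
from dataclasses import dataclass


@dataclass
class Observation:
    """Hypothetical record of one test prompt."""
    prompt: str
    should_trigger: bool
    did_trigger: bool


def triage(observations):
    """Hypothetical helper: return (under-triggered, over-triggered) prompts."""
    under = [o.prompt for o in observations if o.should_trigger and not o.did_trigger]
    over = [o.prompt for o in observations if o.did_trigger and not o.should_trigger]
    return under, over


# Made-up observations for an imaginary weekly-report skill.
log = [
    Observation("Write my weekly report", True, True),       # obvious task
    Observation("Sum up what I did this week", True, False),  # paraphrase
    Observation("Report a bug in my app", False, True),       # unrelated topic
]

under, over = triage(log)
print("Under-triggered:", under)  # Under-triggered: ['Sum up what I did this week']
print("Over-triggered:", over)    # Over-triggered: ['Report a bug in my app']
```

Under-triggered prompts are candidates for new trigger phrases in the description, while over-triggered prompts suggest its scope should be narrower.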
Reference B: YAML frontmatter
Required fields
---
name: skill-name-in-kebab-case
description: What it does and when to use it. Include specific trigger phrases.
---
All optional fields
---
name: skill-name # Required
description: What it does and when to use it. # Required
license: MIT # Optional: license for open-source skills
allowed-tools: "Bash(python:*) Bash(npm:*) WebFetch" # Optional: restrict tool access
metadata: # Optional: custom fields, indented under this key
  author: Company Name
  version: 1.0.0
  mcp-server: server-name
  category: productivity
  tags: [project-management, automation]
  documentation: https://example.com/docs
  support: support@example.com
---
Security notes
Allowed
- Any standard YAML types (strings, numbers, booleans, lists, objects)
- Custom metadata fields
- Long descriptions (up to 1024 characters)
Forbidden
- XML angle brackets (< >), as a security restriction
- Code execution in YAML (frontmatter is read with safe YAML parsing)
- Skill names with a "claude" or "anthropic" prefix (reserved)
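These limits can be sketched as a local pre-check. The example assumes the frontmatter has already been parsed into a dictionary by a safe loader (PyYAML's yaml.safe_load is one option; this guide does not say which parser the platform uses). Both helper names are hypothetical, and the platform's own validation may be stricter.

```python
MAX_DESCRIPTION = 1024
RESERVED_PREFIXES = ("claude", "anthropic")


def strings_in(value):
    """Hypothetical helper: yield every string in nested dicts and lists."""
    if isinstance(value, str):
        yield value
    elif isinstance(value, dict):
        for key, item in value.items():
            yield from strings_in(key)
            yield from strings_in(item)
    elif isinstance(value, list):
        for item in value:
            yield from strings_in(item)


def security_problems(frontmatter):
    """Hypothetical helper: check parsed frontmatter against the notes."""
    problems = []
    if len(frontmatter.get("description", "")) > MAX_DESCRIPTION:
        problems.append("description exceeds 1024 characters")
    # Assumption: the bracket rule also covers nested metadata values.
    if any("<" in s or ">" in s for s in strings_in(frontmatter)):
        problems.append("contains angle brackets")
    if frontmatter.get("name", "").lower().startswith(RESERVED_PREFIXES):
        problems.append("name uses a reserved prefix")
    return problems


# Made-up frontmatter that breaks two rules.
sample = {
    "name": "claude-helper",
    "description": "Formats reports. Use when asked to tidy a report.",
    "metadata": {"tags": ["<b>docs</b>"]},
}
print(security_problems(sample))
# ['contains angle brackets', 'name uses a reserved prefix']
```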
Reference C: Complete skill examples
For full, production-ready skills demonstrating the patterns in this guide:
- Document Skills - PDF, DOCX, PPTX, and XLSX creation
- Example Skills - Various workflow patterns
- Partner Skills Directory - Skills from partners such as Asana, Atlassian, Canva, Figma, Sentry, and Zapier
These repositories are kept up to date and include examples beyond those covered here. Clone them and adapt them as templates for your use case.
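Reusing a cloned skill as a template mostly means copying its folder and updating the name field to match. A minimal sketch, assuming the template's SKILL.md has a single-line name field in its frontmatter; from_template and the folder names are hypothetical.

```python
import re
import shutil
import tempfile
from pathlib import Path


def from_template(template, dest_parent, new_name):
    """Hypothetical helper: copy a skill folder and rename the copy."""
    dest = Path(dest_parent) / new_name
    shutil.copytree(template, dest)  # raises FileExistsError if dest exists
    skill_md = dest / "SKILL.md"
    text = skill_md.read_text(encoding="utf-8")
    # Assumption: the first unindented "name:" line is the frontmatter field.
    text, replaced = re.subn(
        r"^name:.*$", lambda _: f"name: {new_name}", text, count=1, flags=re.MULTILINE
    )
    if replaced == 0:
        raise ValueError("template has no name field")
    skill_md.write_text(text, encoding="utf-8")
    return dest


# Demo with a made-up template standing in for a cloned example skill.
with tempfile.TemporaryDirectory() as tmp:
    template = Path(tmp) / "example-skill"
    template.mkdir()
    (template / "SKILL.md").write_text(
        "---\nname: example-skill\ndescription: Demo.\n---\n", encoding="utf-8"
    )
    copy = from_template(template, tmp, "my-skill")
    print((copy / "SKILL.md").read_text(encoding="utf-8").splitlines()[1])
    # name: my-skill
```

Rewrite the description next so the copy triggers on your use case rather than the template's, and check the template's license before reusing it.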