Chapter 04

Testing and iteration

You can test skills at three levels of rigor, depending on your needs:

  • Manual testing in Claude.ai - Run queries directly and observe behavior. Fast iteration, no setup required.
  • Scripted testing in Claude Code - Automate test cases for repeatable validation across changes.
  • Programmatic testing via the skills API - Build evaluation suites that run systematically against defined test sets.

Choose the approach that matches your quality requirements and the visibility of your skill. A skill used internally by a small team has different testing needs than one deployed to thousands of enterprise users.

We've found that the most effective skill creators iterate on a single challenging task until Claude succeeds, then extract the winning approach into a skill. This draws on Claude's in-context learning and gives faster feedback than testing broadly from the start. Once you have a working foundation, expand to multiple test cases for coverage.
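
The narrow-then-broad workflow can be sketched as two small functions. This is a minimal sketch: the function names, tasks, and drafts are hypothetical, and stub_passes is a phrase-matching stand-in for actually running Claude on a task and judging the result.

```python
from typing import Callable, Optional

# Assumption: a check returns True when `instructions` succeed on `task`.
Check = Callable[[str, str], bool]


def refine_on_one_task(drafts: list[str], hard_task: str, passes: Check) -> Optional[str]:
    """Return the first draft that succeeds on the hard task, or None."""
    for draft in drafts:
        if passes(draft, hard_task):
            return draft
    return None


def find_gaps(instructions: str, tasks: list[str], passes: Check) -> list[str]:
    """Return the tasks that the chosen instructions still fail."""
    return [task for task in tasks if not passes(instructions, task)]


# Hypothetical tasks, each mapped to phrases the instructions must contain.
NEEDS = {
    "create project with tasks": ["create the project", "link each task"],
    "create empty project": ["create the project"],
    "handle duplicate name": ["create the project", "if the name exists"],
}


def stub_passes(instructions: str, task: str) -> bool:
    """Hypothetical stand-in for running Claude and judging its output."""
    return all(phrase in instructions.lower() for phrase in NEEDS[task])


drafts = ["Create the project.", "Create the project, then link each task to it."]
winner = refine_on_one_task(drafts, "create project with tasks", stub_passes)
if winner is not None:
    print(find_gaps(winner, list(NEEDS), stub_passes))  # ['handle duplicate name']
```

The second draft wins on the hard task, and the broader pass then shows which case to work on next.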

Based on early experience, effective skill testing typically covers three areas:

1. Triggering tests

Goal: Ensure your skill loads at the right times.

Test cases

  • ✅ Triggers on obvious tasks
  • ✅ Triggers on paraphrased requests
  • ❌ Doesn't trigger on unrelated topics

Example test suite

Should trigger:
- "Help me set up a new ProjectHub workspace"
- "I need to create a project in ProjectHub"
- "Initialize a ProjectHub project for Q4 planning"

Should NOT trigger:
- "What's the weather in San Francisco?"
- "Help me write Python code"
- "Create a spreadsheet" (unless the ProjectHub skill handles spreadsheets)
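
To rerun this suite after every change, you can store each query with its expected outcome. This is a minimal sketch: run_trigger_suite and stub_loads are hypothetical names, and the stub only matches a keyword, whereas a real check would send the query to Claude and record whether the skill loaded.

```python
from typing import Callable

# (query, should the skill load?) pairs taken from the suite above.
CASES = [
    ("Help me set up a new ProjectHub workspace", True),
    ("I need to create a project in ProjectHub", True),
    ("Initialize a ProjectHub project for Q4 planning", True),
    ("What's the weather in San Francisco?", False),
    ("Help me write Python code", False),
    ("Create a spreadsheet", False),
]


def run_trigger_suite(
    cases: list[tuple[str, bool]], skill_loads: Callable[[str], bool]
) -> list[str]:
    """Return one message per query whose outcome differs from the expectation."""
    failures = []
    for query, expected in cases:
        if skill_loads(query) != expected:
            kind = "undertrigger" if expected else "overtrigger"
            failures.append(f"{kind}: {query}")
    return failures


def stub_loads(query: str) -> bool:
    """Hypothetical stand-in: a keyword match, not how Claude selects skills."""
    return "projecthub" in query.lower()


print(run_trigger_suite(CASES, stub_loads))  # []
```

Labeling each failure by direction tells you whether the skill's description needs to be broader or narrower.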

2. Functional tests

Goal: Verify the skill produces correct outputs.

Test cases

  • Outputs are valid
  • API calls succeed
  • Error handling works
  • Edge cases are covered

Example

Test: Create project with 5 tasks
Given: Project name "Q4 Planning", 5 task descriptions
When: Skill executes workflow
Then:
  - Project created in ProjectHub
  - 5 tasks created with correct properties
  - All tasks linked to project
  - No API errors
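
The Given/When/Then case above maps directly onto assertions. This is a minimal sketch, assuming an in-memory FakeProjectHub with hypothetical create_project and create_task methods; run_workflow is a hypothetical stand-in for the steps the skill would perform.

```python
from dataclasses import dataclass, field


@dataclass
class FakeProjectHub:
    """Hypothetical in-memory stand-in for the ProjectHub API."""

    projects: dict[int, str] = field(default_factory=dict)
    tasks: list[dict] = field(default_factory=list)
    errors: list[str] = field(default_factory=list)

    def create_project(self, name: str) -> int:
        project_id = len(self.projects) + 1
        self.projects[project_id] = name
        return project_id

    def create_task(self, project_id: int, description: str) -> None:
        if project_id not in self.projects:
            # Record the failure so the test can assert that none occurred.
            self.errors.append(f"unknown project {project_id}")
            return
        self.tasks.append({"project_id": project_id, "description": description})


def run_workflow(hub: FakeProjectHub, name: str, descriptions: list[str]) -> int:
    """Hypothetical stand-in for the skill: create the project, then its tasks."""
    project_id = hub.create_project(name)
    for description in descriptions:
        hub.create_task(project_id, description)
    return project_id


def test_create_project_with_5_tasks() -> None:
    # Given: a project name and 5 placeholder task descriptions.
    hub = FakeProjectHub()
    descriptions = [f"Task {n}" for n in range(1, 6)]
    # When: the workflow runs.
    project_id = run_workflow(hub, "Q4 Planning", descriptions)
    # Then: one assertion per expected outcome.
    assert hub.projects[project_id] == "Q4 Planning"
    assert [t["description"] for t in hub.tasks] == descriptions
    assert all(t["project_id"] == project_id for t in hub.tasks)
    assert hub.errors == []


test_create_project_with_5_tasks()
```

Asserting on the resulting state, rather than on the wording of Claude's reply, keeps the test stable when phrasing varies between runs.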

3. Performance comparison

Goal: Prove the skill improves results over a baseline without it.

Use the metrics from Define Success Criteria. Here's what a comparison might look like:

Baseline comparison

Without skill:
- User provides instructions each time
- 15 back-and-forth messages
- 3 failed API calls requiring retry
- 12,000 tokens consumed

With skill:
- Automatic workflow execution
- Only 2 clarifying questions
- 0 failed API calls
- 6,000 tokens consumed
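
Expressing each metric as a relative reduction makes the comparison easier to report. This is a minimal sketch using the sample numbers above; the metric names and the reductions helper are hypothetical, and it assumes that back-and-forth messages and clarifying questions can be compared as a single "exchanges" count.

```python
# Sample figures from the comparison above; lower is better for all three.
# Assumption: messages and clarifying questions both count as "exchanges".
WITHOUT_SKILL = {"exchanges": 15, "failed_api_calls": 3, "tokens": 12_000}
WITH_SKILL = {"exchanges": 2, "failed_api_calls": 0, "tokens": 6_000}


def reductions(baseline: dict[str, int], candidate: dict[str, int]) -> dict[str, float]:
    """Hypothetical helper: (baseline - candidate) / baseline for each metric.

    Metrics with a zero baseline are skipped because the ratio is undefined.
    A negative value means the candidate did worse than the baseline.
    """
    return {
        metric: (before - candidate[metric]) / before
        for metric, before in baseline.items()
        if before != 0
    }


for metric, change in reductions(WITHOUT_SKILL, WITH_SKILL).items():
    print(f"{metric}: {change:.0%} lower")
# exchanges: 87% lower
# failed_api_calls: 100% lower
# tokens: 50% lower
```

Use the same task for both runs so that any difference comes from the skill.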

Using the skill-creator skill

The skill-creator skill can help you build and iterate on skills. It is available in Claude.ai via the plugin directory, or as a download for Claude Code. If you have an MCP server and know your top 2-3 workflows, you can build and test a functional skill in a single sitting, often in 15-30 minutes.

Creating skills

  • Generate skills from natural language descriptions
  • Produce properly formatted SKILL.md with frontmatter
  • Suggest trigger phrases and structure

Reviewing skills

  • Flag common issues (vague descriptions, missing triggers, structural problems)
  • Identify potential over/under-triggering risks
  • Suggest test cases based on the skill's stated purpose
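
To see what these issues look like in a SKILL.md file, consider a rough pre-review check of the frontmatter. This is a minimal sketch, not how skill-creator works: the function names, the 10-word threshold, the "use when" phrase, and the sample file are all hypothetical, and the parser handles only single-line "key: value" fields.

```python
def parse_frontmatter(text: str) -> dict[str, str]:
    """Read single-line "key: value" pairs between the two "---" markers."""
    lines = text.splitlines()
    if not lines or lines[0] != "---" or "---" not in lines[1:]:
        raise ValueError("missing frontmatter markers")
    fields = {}
    for line in lines[1:lines.index("---", 1)]:
        key, separator, value = line.partition(":")
        if separator:
            fields[key.strip()] = value.strip()
    return fields


def review(text: str) -> list[str]:
    """Flag common issues using hypothetical heuristics."""
    try:
        fields = parse_frontmatter(text)
    except ValueError as error:
        return [f"structural problem: {error}"]
    issues = [f"structural problem: no {key}"
              for key in ("name", "description") if not fields.get(key)]
    description = fields.get("description", "")
    if len(description.split()) < 10:  # assumed threshold for "vague"
        issues.append("vague description")
    if "use when" not in description.lower():  # assumed trigger wording
        issues.append("missing triggers")
    return issues


# Hypothetical SKILL.md with a deliberately weak description.
SAMPLE = """---
name: projecthub-setup
description: Helps with projects.
---
Create the project, then add its tasks.
"""

print(review(SAMPLE))  # ['vague description', 'missing triggers']
```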

Iterative improvement

  • When your skill hits edge cases or failures in real use, bring those examples back to skill-creator
  • Example: "Use the issues & solution identified in this chat to improve how the skill handles [specific edge case]"

To use

"Use the skill-creator skill to help me build a skill for [your use case]"

Note: skill-creator helps you design and refine skills but does not execute automated test suites or produce quantitative evaluation results.

Iteration based on feedback

Skills are living documents. Plan to iterate based on three kinds of feedback:

Undertriggering signals

  • Skill doesn't load when it should
  • Users enable it manually
  • Users ask support when to use it

Overtriggering signals

  • Skill loads for irrelevant queries
  • Users disable it
  • Users are confused about its purpose
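
Both triggering problems can be tracked as rates over time. This is a minimal sketch, assuming you keep a hand-labeled log of whether the skill should have loaded and whether it did; the log format, its values, and trigger_rates are hypothetical.

```python
def trigger_rates(log: list[tuple[bool, bool]]) -> dict[str, float]:
    """Hypothetical helper over (should_load, did_load) pairs.

    undertrigger: share of relevant queries where the skill did not load.
    overtrigger: share of irrelevant queries where the skill loaded.
    """
    relevant = [loaded for should, loaded in log if should]
    irrelevant = [loaded for should, loaded in log if not should]
    return {
        "undertrigger": relevant.count(False) / len(relevant) if relevant else 0.0,
        "overtrigger": irrelevant.count(True) / len(irrelevant) if irrelevant else 0.0,
    }


# Made-up log for illustration: 4 relevant queries and 2 irrelevant ones.
LOG = [(True, True), (True, False), (True, True), (True, True),
       (False, False), (False, True)]

print(trigger_rates(LOG))  # {'undertrigger': 0.25, 'overtrigger': 0.5}
```

Watch both rates together, because broadening a description to fix undertriggering can raise overtriggering.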

Execution issues

  • Results are inconsistent across runs
  • API calls fail
  • Users have to correct the output
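
One way to surface execution issues is to run the same request several times and summarize the outcomes. This is a minimal sketch: the Run record, the summarize helper, and the sample values are hypothetical, and it assumes each run's result can be reduced to a short comparable label.

```python
from collections import Counter
from dataclasses import dataclass


@dataclass
class Run:
    """Hypothetical record of one execution of the same request."""

    outcome: str       # short label for the result, e.g. "5 tasks"
    api_failures: int  # failed API calls during the run
    corrected: bool    # whether the user had to fix the output


def summarize(runs: list[Run]) -> dict[str, float]:
    """Return one rate per execution issue; `runs` must not be empty."""
    total = len(runs)
    # Consistency is the share of runs that match the most common outcome.
    _, top_count = Counter(run.outcome for run in runs).most_common(1)[0]
    return {
        "consistency": top_count / total,
        "runs_with_api_failures": sum(run.api_failures > 0 for run in runs) / total,
        "runs_corrected": sum(run.corrected for run in runs) / total,
    }


# Made-up runs for illustration.
RUNS = [
    Run("5 tasks", 0, False),
    Run("5 tasks", 1, False),
    Run("4 tasks", 0, True),
    Run("5 tasks", 0, False),
]

print(summarize(RUNS))
# {'consistency': 0.75, 'runs_with_api_failures': 0.25, 'runs_corrected': 0.25}
```

High consistency alone does not mean the output is right, so read it alongside your functional tests.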